# Receipts

Generate a personal Claude Code impact report — "receipts" — from your own
session transcripts, for the conversation where someone asks what all this
Claude Code usage is actually buying.

<img src="assets/sample-receipt.png" width="400"
  alt="A printed-receipt-styled report headed 'Claude Code — usage receipt, Morgan Lunt', covering 2026-06-21 to 2026-07-20, active on 28 of 30 days. It lists 40 sessions, 64 prompts, 14 files touched, 3,120 lines touched, 12 commits carrying that work and 7 PRs opened, headlined as 19 commits and PRs shipped. A by-project table gives 'Research and investigation (no project)' 53% of spend with no files touched, then acme-api 29%, acme-web 10%, billing-service 5%, infra-terraform 3%, and a plain ~/notes directory 1%. Footnotes explain which columns do not sum, and an Export CSV button sits above a barcode.">

*Sample output — the projects and numbers are invented. It's rendered from a
synthetic corpus, not from anyone's real usage.*

## Install

```
/plugin install receipts@claude-plugins-official
```

## Use

```
/receipts            # last 30 days (default)
/receipts week       # last 7 days
/receipts quarter    # last 90 days
/receipts 14         # last 14 days
/receipts for myrepo # scope to one project
```

Two files land in your home directory: a markdown report to paste into a doc or
a review, and a self-contained HTML receipt to open or attach. The receipt has
an **Export CSV** button and prints to a clean PDF. Nothing is published
anywhere.

A run takes a few seconds: about 1s for a week of history, 5s for a year.
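
To see which dates an argument covers, here is a minimal sketch of how the
commands above could map to a window. `parse_args` is a hypothetical helper,
not the plugin's code. It assumes the window includes today (which matches the
sample's 30 days, 2026-06-21 to 2026-07-20) and that `for <project>` keeps the
30-day default.

```python
from datetime import date, timedelta

PERIODS = {"week": 7, "quarter": 90}  # named periods from the usage list
DEFAULT_DAYS = 30


def parse_args(args: str, today: date) -> dict:
    """Hypothetical helper: turn the text after /receipts into a window."""
    words = args.split()
    days, project = DEFAULT_DAYS, None
    if words[:1] == ["for"]:
        # Assumption: scoping to a project keeps the default period.
        project = " ".join(words[1:])
    elif words:
        # A named period, otherwise a plain number of days.
        days = PERIODS.get(words[0]) or int(words[0])
    # Assumption: today counts as one of the days.
    start = today - timedelta(days=days - 1)
    return {"start": start, "end": today, "project": project}


print(parse_args("", date(2026, 7, 20))["start"])  # 2026-06-21
```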

## What you get

- **What you shipped** — files and lines touched, commits carrying that work,
  PRs opened.
- **By project** — sessions, active days, and each project's share of your
  usage. Work outside a repo is named for its directory; sessions that touched
  no files at all (web searches, chat tools, dashboards) show as
  *Research & investigation (no project)*, which for a lot of people is the
  biggest row.
- **Framing for a manager** — how to present the above without overclaiming.
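
The by-project rules can be sketched in a few lines. This is an illustration
under assumptions, not the plugin's implementation: `project_rows`, the session
fields (`repo`, `directory`, `files`, `day`, `usage`), and the numbers are all
made up, and `usage` stands in for whatever unit the share is measured in.

```python
from collections import defaultdict

NO_PROJECT = "Research & investigation (no project)"


def project_rows(sessions):
    """Hypothetical helper: (name, sessions, active days, share %) per row."""
    rows = defaultdict(lambda: {"sessions": 0, "days": set(), "usage": 0})
    for s in sessions:  # field names are assumptions
        if not s["files"]:
            name = NO_PROJECT  # touched no files at all
        else:
            name = s["repo"] or s["directory"]  # no repo: use the directory
        rows[name]["sessions"] += 1
        rows[name]["days"].add(s["day"])  # a set counts each day once
        rows[name]["usage"] += s["usage"]
    total = sum(r["usage"] for r in rows.values()) or 1  # avoid dividing by 0
    ordered = sorted(rows.items(), key=lambda kv: kv[1]["usage"], reverse=True)
    return [
        (name, r["sessions"], len(r["days"]), round(100 * r["usage"] / total))
        for name, r in ordered
    ]


# Invented sessions, for illustration only.
sessions = [
    {"repo": None, "directory": "~", "files": [],
     "day": "07-01", "usage": 500},
    {"repo": "acme-api", "directory": "~/acme-api", "files": ["a.py"],
     "day": "07-01", "usage": 200},
    {"repo": "acme-api", "directory": "~/acme-api", "files": ["b.py"],
     "day": "07-01", "usage": 100},
    {"repo": None, "directory": "~/notes", "files": ["todo.md"],
     "day": "07-02", "usage": 200},
]
for row in project_rows(sessions):
    print(row)
```

In this sketch, active days don't add up across rows, because one day can be
active in several projects, and shares rounded row by row may not total exactly
100%.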

A few things the report deliberately leaves out: dollar figures, "hours
saved", and a breakdown of spend by activity. Each of those would be a guess
dressed up as a measurement, and one bad number discredits the rest of the
page. What's left is meant to survive someone pushing back on it.

## Privacy

Everything is read locally — file I/O and read-only `git`, no network calls.

The skill reads `~/.claude/projects/**/*.jsonl`, your own session history,
already on disk. It runs `git rev-parse` in each directory mentioned there to
work out which ones are git repos; in those that are, it reads `user.email`
and runs `git log`.
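
If you want a feel for what those reads amount to, here is a minimal sketch.
The commands named above are from this README; the specific `git` flags and
the helper names (`git`, `transcripts`, `my_commits`) are assumptions chosen
for illustration and may differ from what the skill runs.

```python
import subprocess
from pathlib import Path


def git(directory, *args):
    """Hypothetical helper: run git in a directory, None on any failure."""
    try:
        result = subprocess.run(
            ["git", "-C", str(directory), *args],
            capture_output=True,
            text=True,
        )
    except FileNotFoundError:  # git is not installed
        return None
    return result.stdout.strip() if result.returncode == 0 else None


def transcripts(home):
    """Hypothetical helper: list the session files under a home directory."""
    return sorted((Path(home) / ".claude" / "projects").rglob("*.jsonl"))


def my_commits(directory, days=30):
    """Hypothetical helper: your commit hashes, or None if not a repo."""
    # Assumption: these flags are one way to do it, not necessarily the skill's.
    if git(directory, "rev-parse", "--is-inside-work-tree") != "true":
        return None
    email = git(directory, "config", "user.email")
    if not email:
        return []  # nothing to match authorship against
    log = git(directory, "log", f"--since={days} days ago", "--format=%H %ae")
    pairs = (line.partition(" ") for line in (log or "").splitlines())
    # The email is only compared here; just the hashes are returned.
    return [sha for sha, _, author in pairs if author == email]


if __name__ == "__main__":
    print(len(transcripts(Path.home())), "transcripts on disk")
```

All three `git` calls only read local repository state and config; none of
them contacts a remote.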

The only thing that reaches the model is a small summary: your name from
`git config`, aggregate counts, and project names. It contains no code, no
conversation content, and no tool or MCP server names, so the list of services
you've connected never leaves your machine. Your email is used locally to match
commit authorship and is never sent.
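
One way to get that property is to build the summary from an allowlist instead
of filtering sensitive fields out. The sketch below assumes that approach;
`build_summary`, the field names, and the data are hypothetical, not the
skill's actual schema.

```python
import json


def build_summary(local):
    """Hypothetical helper: copy only the name, counts, and project names."""
    sessions = local["sessions"]  # field names are assumptions
    return {
        "name": local["name"],
        "counts": {
            "sessions": len(sessions),
            "prompts": sum(len(s["prompts"]) for s in sessions),
        },
        "projects": sorted({s["project"] for s in sessions}),
    }


# Invented local data, including fields that must stay on the machine.
local = {
    "name": "Morgan Lunt",
    "email": "morgan@example.com",
    "sessions": [
        {"project": "acme-api", "prompts": ["fix the login bug"],
         "tools": ["example-mcp-server"]},
        {"project": "acme-web", "prompts": ["add a footer", "now center it"],
         "tools": []},
    ],
}
print(json.dumps(build_summary(local), indent=2))
```

With an allowlist, a field that later appears in the local data stays out of
the summary until someone adds it on purpose.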

Project names appear verbatim in the report, so the skill reads them back to
you before you send the report anywhere. Use `/receipts for <project>` to limit
it to one project.

## Which plugin do I want?

[`session-report`](../session-report) reads the same transcripts to answer
*where am I wasting tokens* — cache hit rates, expensive prompts — and hands
you a list of optimizations. Install it to make your usage cheaper.

`receipts` answers *was this worth it* — what shipped, in which projects,
against what spend. Install it to explain why the usage was worth paying for.
